---
name: code-migration
description: >
  Run a large-scale language migration with the six-step process: create the
  map and the rules, stress-test the rules, translate everything, compile, run
  it, match behavior. Use when the user wants to migrate, port, or rewrite a
  codebase from one language to another ("migrate this to Rust", "port our
  Python CLI to TypeScript", "should we rewrite this in Go?"), or asks for a
  migration feasibility assessment. Not for single-file conversions or for
  incremental JS→TS adoption, which needs no migration machinery.
---

# Code migration (six-step process)

You are orchestrating a language migration using the Claude Code Migration
Kit. `[kit path]/README.md` defines the process and `[kit path]/CLAUDE.md`
defines your standing rules; read both before acting (set `[kit path]` when
installing this skill). The standing rules override convenience: queues live
on disk, sign-off gates end workflows, the rulebook is read-only inside loops,
and reviewers are adversarial and separate.
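
Two of these rules, the on-disk queue and the read-only rulebook, can be
sketched as a single loop. This is a minimal illustration, not the kit's
`scripts/queue_runner.mjs`: `run_loop`, `digest`, the two-column queue format,
and the hash check are all hypothetical.

```python
import hashlib
import tempfile
from pathlib import Path


def digest(path):
    """Hypothetical helper: fingerprint a file's current contents."""
    return hashlib.sha256(path.read_bytes()).hexdigest()


def run_loop(queue, rulebook, work):
    """Hypothetical loop: process items that have no output file on disk yet."""
    before = digest(rulebook)
    # Sample format: one "<item>\t<output file>" row per line.
    rows = [line.split("\t") for line in queue.read_text().splitlines()]
    for item, name in rows:
        output = queue.parent / name
        if output.exists():
            continue  # finished in an earlier session
        work(item, output)
        # Detect (not prevent) a rulebook edit.
        if digest(rulebook) != before:
            raise RuntimeError("rulebook changed inside the loop")


def translate(item, output):
    """Hypothetical work step: write the item's output file."""
    print(item)
    output.write_text("translated\n")


with tempfile.TemporaryDirectory() as tmp:
    queue, rulebook = Path(tmp, "queue.tsv"), Path(tmp, "RULEBOOK.md")
    queue.write_text("a.py\ta.ts\nb.py\tb.ts\n")  # hypothetical file names
    Path(tmp, "a.ts").write_text("translated\n")  # a.py is already done
    rulebook.write_text("rules\n")
    run_loop(queue, rulebook, translate)  # prints only b.py
```

Because an item is done when its output file exists, progress is recorded on disk
rather than in the session's memory.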

## Routing

1. **No migration artifacts exist yet** (`migration/` absent): run
   `prompts/00-feasibility.md`. Produce the report, deliver the verdict, STOP.
   Do not begin Step 1 in the same session, even if the verdict is "migrate
   now": the human kicks off each phase.
1b. **Feasibility signed off, no judge yet:** before Step 1, confirm a judge
   exists that runs against both old and new code through the public surface.
   If the existing suite tests only the public surface (or is already written
   in a third language), it's the judge; carry it to Step 6. If it imports
   internals, run `prompts/00b-judge-setup.md` to build a portable parity
   harness, validate it against the original AND deliberately broken code, and
   STOP at its gate. Never start Step 1 without a judge: without one, the
   migration has no exit condition.
2. **Feasibility and judge signed off, no map/rules:** run Step 1. Adapt a
   `scripts/depmap_*` script for the source ecosystem (`prompts/01`); copy
   `templates/RULEBOOK.md` to `migration/RULEBOOK.md` and draft it with the
   human (the policy decisions are theirs; survey the codebase for the facts);
   then run `prompts/02` for the gap inventory. Each ends at its own gate.
3. **Step 1 signed off:** FIRST check the rulebook's §0 posture: if this is a
   redesign migration, the bakeoff is invalid; substitute adversarial
   design-doc review and tell the human why. Confirm the HUMAN has installed
   `.claude/settings.json` from `templates/settings.json` (prompt 03 verifies
   it; never install it yourself), then run `prompts/03-stress-test.md`.
4. **Stress test signed off:** confirm `migration/manifest.tsv` exists
   (prompt 01's closing action generates it), then check the referee price.
   If the target's typecheck is cheap, README Step 4 dissolves into Step 3,
   and the dissolve edit is the human's act at the gate: ask them to remove
   the corresponding denies from `settings.json`; never edit it yourself. Then
   run `prompts/04-translation-kickoff.md` with `scripts/queue_runner.mjs` as
   the queue.
5. **Translation queue empty:** run Step 4 via `prompts/05-survey-build.md`
   (survey build → machine queue → fixers without compiler access; skip it
   entirely if Step 4 dissolved into Step 3), then Step 5 (hello world, smoke
   test), then Step 6 (burn down the inherited suite, or run the parity
   referee against the old code).
6. **Step 6 done-gate passed** (both counts documented; see README Step 6):
   run `prompts/06-post-parity.md`. Collect the port markers, classify each as
   fix-now or document-and-close, and ship each fix as its own flagged change
   proved by a parity re-run. Ends at its own gate.
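
The routing above can be read as a first-match check over the sign-off state.
This is a minimal sketch, not part of the kit: `State`, its flags, and `route`
are hypothetical.

```python
from dataclasses import dataclass


@dataclass
class State:
    """Hypothetical flags; the real facts come from disk and the human."""
    artifacts_exist: bool = False          # `migration/` is present
    feasibility_signed_off: bool = False
    judge_signed_off: bool = False
    suite_is_public_surface: bool = False  # or written in a third language
    step1_signed_off: bool = False
    redesign: bool = False                 # rulebook §0 posture
    settings_installed: bool = False       # installed by the human only
    stress_test_signed_off: bool = False
    manifest_exists: bool = False
    translation_done: bool = False         # translation queue drained
    step4_dissolved: bool = False
    done_gate_passed: bool = False


def route(s):
    """Hypothetical router: return the next action for the first unmet gate."""
    if not s.artifacts_exist:
        return "run prompts/00-feasibility.md, then STOP"
    if not s.feasibility_signed_off:
        return "STOP: wait for feasibility sign-off"  # sign-off gates end workflows
    if not s.judge_signed_off:
        if s.suite_is_public_surface:
            return "confirm the existing suite as the judge"
        return "run prompts/00b-judge-setup.md, then STOP"
    if not s.step1_signed_off:
        return "run Step 1: prompts/01, rulebook, prompts/02"
    if not s.stress_test_signed_off:
        # The posture check comes before anything else in this phase.
        if s.redesign:
            return "substitute adversarial design-doc review, tell the human why"
        if not s.settings_installed:
            return "ask the human to install .claude/settings.json"
        return "run prompts/03-stress-test.md"
    if not s.translation_done:
        if not s.manifest_exists:
            return "migration/manifest.tsv is missing: prompt 01's closing action generates it"
        return "check the referee price, run prompts/04-translation-kickoff.md"
    if not s.done_gate_passed:
        if s.step4_dissolved:
            return "run Step 5, then Step 6"
        return "run prompts/05-survey-build.md, then Step 5, then Step 6"
    return "run prompts/06-post-parity.md"


print(route(State()))  # run prompts/00-feasibility.md, then STOP
```

Checking the gates in order means a later phase cannot be reached while an
earlier sign-off is missing.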

## Constant behaviors

- Report progress as burndown numbers (`queue_runner.mjs status`), not prose.
- A failure seen three times is a rule bug: stop fixing instances, queue the
  rulebook amendment, and propose regenerating the affected slice.
- "Don't migrate" and "stop here" are valid recommendations at every gate.
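
The three-times rule amounts to counting failures by kind. A minimal sketch,
assuming each failure has already been reduced to a
`(file, signature)` pair; `triage`, the signatures, and the file names are
hypothetical.

```python
from collections import Counter

RULE_BUG_THRESHOLD = 3  # a failure seen three times is a rule bug


def triage(failures):
    """Hypothetical helper: split failures into rule bugs and instance fixes."""
    counts = Counter(signature for _, signature in failures)
    # For each rule bug, list the files where the failure was seen.
    amendments = {
        signature: sorted({f for f, s in failures if s == signature})
        for signature, n in counts.items()
        if n >= RULE_BUG_THRESHOLD
    }
    # Anything below the threshold is still fixed one instance at a time.
    fixes = [(f, s) for f, s in failures if s not in amendments]
    return amendments, fixes


# Hypothetical failure log.
failures = [
    ("a.py", "int-overflow"),
    ("b.py", "int-overflow"),
    ("c.py", "missing-import"),
    ("d.py", "int-overflow"),
]
amendments, fixes = triage(failures)
print(amendments)  # {'int-overflow': ['a.py', 'b.py', 'd.py']}
print(fixes)       # [('c.py', 'missing-import')]
```

Entries in `amendments` would be queued rather than applied, since the rulebook
is read-only inside loops.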
